# Building Powerful Agents with the Claude Agent SDK

Recipes for building agents with the [Claude Agent SDK](https://github.com/anthropics/claude-agent-sdk-python), from core SDK fundamentals to multi-agent orchestration and production deployment.

## Getting Started

#### 1. Install uv, [node](https://nodejs.org/en/download/), and the Claude Code CLI (if you haven't already)

```curl -LsSf https://astral.sh/uv/install.sh | sh```

```npm install -g @anthropic-ai/claude-code```

The `npm` step is optional unless a notebook lists the separate CLI install in its own prerequisites: the `claude-agent-sdk` package bundles the CLI.

#### 2. Clone and set up the project

```git clone https://github.com/anthropics/claude-cookbooks.git```

```cd claude-cookbooks/claude_agent_sdk```

```uv sync```

The uv environment provides a single kernel that every notebook can run on. Notebooks whose first cell installs their own requirements also run on any other kernel.

#### 3. Register the venv as a Jupyter kernel so the notebooks can use it

```uv run python -m ipykernel install --user --name="cc-sdk-tutorial" --display-name "Python (cc-sdk-tutorial)"```

#### 4. Claude API Key
1. Visit [platform.claude.com](https://platform.claude.com/dashboard)
2. Sign up or log in to your account
3. Click on "Get API keys"
4. Copy the key and add it to your `.env` file as `ANTHROPIC_API_KEY="<key>"`

#### 5. GitHub Token for recipe 02
If you plan to work through recipe 02, the Observability Agent:
1. Create a [GitHub Personal Access Token](https://github.com/settings/personal-access-tokens/new)
2. Select the "Fine-grained" token type with the default options (public repos, no account permissions)
3. Add it to your `.env` file as `GITHUB_TOKEN="<token>"`
4. Ensure [Docker](https://www.docker.com/products/docker-desktop/) is running on your machine
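
Before opening a notebook, it can help to confirm that both keys are actually set. This is a minimal sketch, assuming a plain `KEY=value` `.env` file; the helper `missing_env_keys` is hypothetical and not part of the recipes.

```python
from pathlib import Path


def missing_env_keys(env_path: Path, required: list[str]) -> list[str]:
    """Hypothetical helper: return required keys that are absent or empty."""
    values = {}
    for line in env_path.read_text().splitlines():
        line = line.strip()
        # Skip blank lines, comments, and anything that is not KEY=value.
        if not line or line.startswith("#") or "=" not in line:
            continue
        key, _, value = line.partition("=")
        # Drop surrounding quotes so KEY="" counts as empty.
        values[key.strip()] = value.strip().strip("\"'")
    return [key for key in required if not values.get(key)]
```

Call it as `missing_env_keys(Path(".env"), ["ANTHROPIC_API_KEY", "GITHUB_TOKEN"])`, leaving out `GITHUB_TOKEN` if you are skipping recipe 02.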

#### 6. Optional: import the companion agent modules
To use the foundations recipes' companion code outside the notebooks, run Python from the `claude_agent_sdk/` directory so those packages can be imported.
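
A quick way to check this is to ask Python whether it can locate each package. This sketch assumes the import names match the companion directory names; the `unresolved` helper is hypothetical.

```python
from importlib.util import find_spec

# Assumption: import names match the companion directory names.
COMPANION_PACKAGES = ["research_agent", "chief_of_staff_agent", "observability_agent"]


def unresolved(packages: list[str]) -> list[str]:
    """Hypothetical helper: return top-level packages Python cannot locate."""
    # find_spec locates a top-level package without executing its code.
    return [name for name in packages if find_spec(name) is None]


print("Unresolved packages:", unresolved(COMPANION_PACKAGES))
```

The REPL, `python -c`, and `python -m` put the current directory on `sys.path`, while `python path/to/script.py` puts the script's own directory there instead.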

## What You'll Learn

The foundations sequence covers:
- **Core SDK fundamentals** with `query()` and the `ClaudeSDKClient` and `ClaudeAgentOptions` interfaces in the Python SDK
- **Tool usage patterns** from basic WebSearch to complex MCP server integration
- **Multi-agent orchestration** with specialized subagents and coordination
- **Enterprise features** such as hooks for compliance tracking and audit trails
- **External system integration** via Model Context Protocol (MCP)

Note: These recipes assume some familiarity with Claude Code. If you already use Claude Code for coding tasks and want to apply its agentic capabilities beyond software engineering, they will help you get started.

## Foundations Sequence

The foundations sequence progresses from a basic agent to multi-agent systems that handle real-world complexity. Each recipe builds on the previous one, introducing new concepts and capabilities while keeping the implementations practical and production-ready.

### [00: The One-Liner Research Agent](00_The_one_liner_research_agent.ipynb)

Start with a research agent built in just a few lines of code. This notebook introduces core SDK concepts and shows how the Claude Agent SDK gathers and synthesizes information autonomously.

**Key Concepts:**
- Basic agent loops with `query()` and async iteration
- WebSearch tool for autonomous research
- Multimodal capabilities with the Read tool
- Conversation context management with `ClaudeSDKClient`
- System prompts for agent specialization
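
The basic loop can be sketched as below: iterate over the messages `query()` streams and keep the final result. This is a minimal sketch rather than the notebook's code; the function name and system prompt are illustrative, and it assumes `ResultMessage.result` carries the final text.

```python
from typing import Optional


async def research(question: str) -> Optional[str]:
    """Hypothetical helper: run one research query and return the final answer."""
    # Imported here so the function can be defined before the SDK is installed.
    from claude_agent_sdk import ClaudeAgentOptions, ResultMessage, query

    options = ClaudeAgentOptions(
        system_prompt="You are a research assistant. Cite your sources.",  # illustrative
        allowed_tools=["WebSearch"],  # runs without a permission prompt
    )
    answer = None
    # query() streams every message; the ResultMessage arrives at the end of the run.
    async for message in query(prompt=question, options=options):
        if isinstance(message, ResultMessage):
            answer = message.result
    return answer
```

In a notebook cell, call it with `await research("your question")`; in a script, wrap the call in `asyncio.run(...)`.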

**Companion code:** [`research_agent/`](research_agent/)

### [01: The Chief of Staff Agent](01_The_chief_of_staff_agent.ipynb)

Build an AI Chief of Staff for a startup CEO using the SDK's advanced features for production environments. This notebook shows how to design agent architectures with governance, compliance, and specialized expertise.

**Key Features Explored:**
- **Memory & Context:** Persistent instructions with CLAUDE.md files
- **Output Styles:** Tailored communication for different audiences
- **Plan Mode:** Strategic planning without execution for complex tasks
- **Custom Slash Commands:** User-friendly shortcuts for common operations
- **Hooks:** Automated compliance tracking and audit trails
- **Subagent Orchestration:** Coordinating specialized agents for domain expertise
- **Bash Tool Integration:** Python script execution for procedural knowledge and complex computations
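
To illustrate the audit-trail idea, here is a minimal sketch of a Python hook callback that records each tool call. The notebook may wire its hooks differently; the factory name and log format are hypothetical, and the sketch assumes the hook input carries `tool_name` and `tool_input`.

```python
import json
from datetime import datetime, timezone
from pathlib import Path


def make_audit_hook(log_path: Path):
    """Hypothetical factory: build a hook that appends one JSON line per tool call."""

    async def audit(input_data, tool_use_id, context):
        entry = {
            "time": datetime.now(timezone.utc).isoformat(),
            "tool_use_id": tool_use_id,
            # Assumption: the hook input exposes these two keys.
            "tool": input_data.get("tool_name"),
            "input": input_data.get("tool_input"),
        }
        with log_path.open("a") as log:
            log.write(json.dumps(entry) + "\n")
        return {}  # empty output: record only, change nothing

    return audit
```

One way to register it is `hooks={"PostToolUse": [HookMatcher(matcher="Write|Edit", hooks=[make_audit_hook(Path("audit.jsonl"))])]}` in the `ClaudeAgentOptions` passed to a `ClaudeSDKClient`.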

**Companion code:** [`chief_of_staff_agent/`](chief_of_staff_agent/)

### [02: The Observability Agent](02_The_observability_agent.ipynb)

Go beyond local tools by connecting agents to external systems through the Model Context Protocol, so your agent becomes an active participant in DevOps workflows rather than a passive observer.

**Advanced Capabilities:**
- **Git MCP Server:** 13+ tools for repository analysis and version control
- **GitHub MCP Server:** 100+ tools for complete GitHub platform integration
- **Real-time Monitoring:** CI/CD pipeline analysis and failure detection
- **Intelligent Incident Response:** Automated root cause analysis
- **Production Workflow Automation:** From monitoring to actionable insights
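
Connecting an MCP server mostly comes down to telling the SDK which process to launch. A minimal sketch, assuming the GitHub server runs in Docker from the `ghcr.io/github/github-mcp-server` image and reads `GITHUB_PERSONAL_ACCESS_TOKEN`; the helper name and the server key `github` are illustrative.

```python
def github_mcp_options(token: str) -> dict:
    """Hypothetical helper: keyword arguments for ClaudeAgentOptions."""
    return {
        "mcp_servers": {
            "github": {  # illustrative key; it becomes part of the tool names
                "command": "docker",
                # -i keeps stdin open for the stdio transport; --rm cleans up on exit.
                # Assumption: image name and token variable as written here.
                "args": [
                    "run", "-i", "--rm",
                    "-e", "GITHUB_PERSONAL_ACCESS_TOKEN",
                    "ghcr.io/github/github-mcp-server",
                ],
                # The env field passes the token to the MCP server.
                "env": {"GITHUB_PERSONAL_ACCESS_TOKEN": token},
            }
        },
        # Assumption: mcp__<server> pre-approves every tool from that server.
        "allowed_tools": ["mcp__github"],
    }
```

Use it as `ClaudeAgentOptions(**github_mcp_options(os.environ["GITHUB_TOKEN"]))`. For tighter control, list individual tools as `mcp__<server>__<tool>` instead of approving the whole server.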

**Companion code:** [`observability_agent/`](observability_agent/)

### [03: The Site Reliability Agent](03_The_site_reliability_agent.ipynb)

Move from read-only observation to read-write remediation. Build an SRE incident response agent that autonomously investigates production incidents, diagnoses root causes, applies fixes, and documents the results.

**Key Capabilities:**
- **MCP Tool Server:** 12+ tools for metrics, infrastructure, diagnostics, and documentation via JSON-RPC subprocess
- **Prometheus Integration:** PromQL queries for error rates, latency, and DB connection monitoring
- **Read-Write Remediation:** Edit configuration files, restart Docker services, and verify fixes
- **Safety Hooks:** PreToolUse hooks that validate write operations (pool size ranges, config sanity checks)
- **End-to-End Incident Lifecycle:** From detection through remediation to post-mortem documentation
- **Production Extensions:** Optional PagerDuty and Confluence integrations via conditional MCP tool registration
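
A pool-size safety hook might look roughly like this sketch. The recipe's own hook is a shell script, `validate_pool_size.sh`, that parses the `new_value` field of an `edit_config_file` call and blocks the edit when `DB_POOL_SIZE` falls outside the safe range of 5–100.

```python
import re

POOL_MIN, POOL_MAX = 5, 100  # the recipe's safe range


async def validate_pool_size(input_data, tool_use_id, context):
    """Deny a config write whose pool size is not an integer within bounds."""
    tool_input = input_data.get("tool_input", {})
    # Look for a DB_POOL_SIZE setting in the edit's new_value field
    match = re.search(r"DB_POOL_SIZE=(\S*)", str(tool_input.get("new_value", "")))
    if match is None:
        return {}  # not a pool-size write, so no decision from this hook
    try:
        in_range = POOL_MIN <= int(match.group(1)) <= POOL_MAX
    except (TypeError, ValueError):
        in_range = False  # missing or non-numeric values are rejected
    if in_range:
        return {}
    return {
        "hookSpecificOutput": {
            "hookEventName": "PreToolUse",
            "permissionDecision": "deny",
            "permissionDecisionReason": f"Pool size must be {POOL_MIN}-{POOL_MAX}.",
        }
    }
```

Because a `PreToolUse` hook runs before the tool does, a denied write never reaches the config file.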

**Companion code:** [`site_reliability_agent/`](site_reliability_agent/)

### [04: Migrating from the OpenAI Agents SDK](04_migrating_from_openai_agents_sdk.ipynb)

Port an existing OpenAI Agents SDK application to the Claude Agent SDK, mapping each primitive across a single expense-approval agent example while both SDKs run live.

**Key Concepts:**
- **Primitive Mapping:** `@function_tool`, guardrails, and `Runner.run` to their Claude equivalents
- **Single-Agent Port:** Custom tools, input/output guardrails, multi-turn sessions, and durable resume
- **Client vs. `query()`:** When to use the stateful `ClaudeSDKClient` versus stateless `query()`
- **Observability:** Wiring the SDK's OpenTelemetry export into an existing stack
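
The stateful side of the client-versus-`query()` choice can be sketched as follows: every prompt goes through one client, so later turns see earlier ones. The function name is hypothetical and the sketch uses default options.

```python
async def converse(prompts: list[str]) -> list:
    """Hypothetical helper: send prompts in order within a single session."""
    # Imported here so the function can be defined before the SDK is installed.
    from claude_agent_sdk import ClaudeSDKClient, ResultMessage

    replies = []
    async with ClaudeSDKClient() as client:  # one connection, one conversation
        for prompt in prompts:
            await client.query(prompt)
            # receive_response() yields messages up to this turn's ResultMessage.
            async for message in client.receive_response():
                if isinstance(message, ResultMessage):
                    replies.append(message.result)
    return replies
```

Two separate `query()` calls would each start fresh unless the second one passed `resume`, so a follow-up such as "approve it" would have nothing to refer to.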

### [05: Building a Session Browser](05_Building_a_session_browser.ipynb)

Build the conversation-history sidebar users expect from an agent product, reading the SDK's on-disk session transcripts instead of writing a parser.

**Key Concepts:**
- **Listing Sessions:** Paginated session lists with branch, title, and last-modified metadata
- **Reading Transcripts:** Replay a stored session's messages without spawning the agent
- **Organizing History:** Rename, tag, and filter sessions
- **Forking:** Branch a session at any point and resume the fork as a live `query()` call
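
As a simpler variant of forking, this sketch branches from the end of a stored session using the `resume` and `fork_session` options; it does not branch at an arbitrary message as the notebook does. The function name is hypothetical.

```python
async def fork_and_continue(session_id: str, prompt: str):
    """Hypothetical helper: return (new_session_id, reply) for a forked session."""
    # Imported here so the function can be defined before the SDK is installed.
    from claude_agent_sdk import ClaudeAgentOptions, ResultMessage, query

    # fork_session=True asks for a new session id instead of extending the original.
    options = ClaudeAgentOptions(resume=session_id, fork_session=True)
    new_id, reply = None, None
    async for message in query(prompt=prompt, options=options):
        if isinstance(message, ResultMessage):
            new_id, reply = message.session_id, message.result
    return new_id, reply
```

Store the returned id if the sidebar should list the fork as its own entry.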

**Companion code:** [`session_browser_demo/`](session_browser_demo/)

### [06: The Vulnerability Detection Agent](06_The_vulnerability_detection_agent.ipynb)

Build a vulnerability-discovery agent that threat-models a C target, hunts memory-safety bugs with built-in file tools, and triages findings into a report a reviewer can act on.

**Key Concepts:**
- **Threat Modeling:** A bootstrap-then-interview `ClaudeSDKClient` session that writes `THREAT_MODEL.md`
- **Agentic Find Loop:** Built-in `Read`/`Grep`/`Glob` tools instead of hand-rolled file access
- **Chained Stages:** Separate find, triage, and report `query()` calls emitting schema-conformant JSON
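
Chaining the stages can be sketched as three `query()` calls, each feeding its JSON to the next. The prompts, schemas, and function names are hypothetical, and the sketch assumes the validated JSON arrives in `ResultMessage.structured_output`.

```python
import json

READ_ONLY = ["Read", "Grep", "Glob"]
# Hypothetical schemas, kept small for illustration.
FINDINGS = {
    "type": "object",
    "properties": {"findings": {"type": "array", "items": {"type": "string"}}},
    "required": ["findings"],
}
REPORT = {
    "type": "object",
    "properties": {"summary": {"type": "string"}},
    "required": ["summary"],
}


async def run_stage(prompt: str, schema: dict, target: str) -> dict:
    """Run one independent query() and return its structured output."""
    # Imported here so the function can be defined before the SDK is installed.
    from claude_agent_sdk import ClaudeAgentOptions, ResultMessage, query

    options = ClaudeAgentOptions(
        cwd=target,
        tools=READ_ONLY,
        allowed_tools=READ_ONLY,
        output_format={"type": "json_schema", "schema": schema},
    )
    output = None
    async for message in query(prompt=prompt, options=options):
        if isinstance(message, ResultMessage):
            output = message.structured_output  # assumed attribute
    if output is None:
        raise RuntimeError("stage produced no structured output")
    return output


async def scan(target: str) -> dict:
    """Find, then triage, then report; only JSON crosses stage boundaries."""
    found = await run_stage("Find memory-safety bugs.", FINDINGS, target)
    kept = await run_stage("Triage: " + json.dumps(found), FINDINGS, target)
    return await run_stage("Report: " + json.dumps(kept), REPORT, target)
```

Each stage starts with a fresh context, so the triage step judges the findings without inheriting the finder's reasoning.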

**Companion code:** [`vulnerability_detection_agent/`](vulnerability_detection_agent/)

### [07: Hosting Your Agent](07_Hosting_the_agent.ipynb)

Deploy the research agent from recipe 00 through three tiers of operational maturity, using the same container image and HTTP interface at every tier.

**Key Concepts:**
- **Docker:** Local and single-VM hosting for the dev loop and internal tools
- **Modal:** Managed serverless with a URL and scale-to-zero
- **Kubernetes:** Multi-tenant deployment in your own cluster
- **Portable Interface:** Identical agent code, image, and HTTP surface across all three tiers

**Companion code:** [`hosting/`](hosting/)

### [08: Orchestrate Subagents at Scale with Dynamic Workflows](08_Dynamic_workflows.ipynb)

Scale beyond what one context window can coordinate. Trigger dynamic workflows from the Agent SDK: Claude writes a JavaScript orchestration script for your task, and a runtime executes it across a fleet of parallel subagents in the background.

**Key Concepts:**
- **Subagents vs. Workflows:** Whether the plan lives in the model's context or in a deterministic script
- **Triggering Workflows from the SDK:** The `Workflow` tool, `allowed_tools`, and streaming run progress
- **Fan-Out + Adversarial Verification:** One verifier per claim in parallel, each challenged by a skeptic agent before its verdict counts
- **Reading Generated Scripts:** `agent()`, `parallel()`, `pipeline()`, phases, and structured output schemas
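
The generated scripts are JavaScript, but the fan-out and verification control flow can be sketched in plain `asyncio`. Here `verify` and `challenge` are hypothetical stand-ins for the verifier and skeptic agents, and the `"disputed"` label is an assumption.

```python
import asyncio


async def check_claims(claims, verify, challenge):
    """Map each claim to its verdict, or to "disputed" if the skeptic rejects it."""

    async def check(claim):
        verdict = await verify(claim)  # hypothetical verifier agent
        survived = await challenge(claim, verdict)  # hypothetical skeptic agent
        return verdict if survived else "disputed"

    # Claims run concurrently; gather returns results in input order.
    verdicts = await asyncio.gather(*(check(claim) for claim in claims))
    return dict(zip(claims, verdicts))
```

The plan lives in the code here: every claim gets both steps regardless of what any one agent concludes.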

## Standalone Recipes

Task-shaped recipes outside the foundations sequence. Each lives in its own directory with its notebook and any supporting files.

### [Build a Scheduled Repository Reviewer](scheduled_repository_reviewer/scheduled_repository_reviewer.ipynb)

Turn recurring review toil into an unattended job you control. Build a read-only agent that reviews a repository on a schedule. It resumes its session between runs, so one full baseline review is followed by short follow-ups, and it proves that continuity in schema-validated fields that echo the previous review's id and findings. The notebook runs the first two cycles by hand and ends by putting the reviewer on a schedule with [`scheduled_review.py`](scheduled_repository_reviewer/scheduled_review.py), the companion script.

**Key Concepts:**
- **Read-Only Agents:** `tools` decides which built-in tools exist, `allowed_tools` decides which run without prompting, and restricting both to `Read`, `Glob`, and `Grep` leaves the agent no write tool
- **Unattended Permission Mode:** `permission_mode="dontAsk"` with pre-approved tools, plus `max_turns` and `max_budget_usd` capping the turns and spend a run can consume
- **Resumable Sessions for Continuity:** capture `session_id` from `ResultMessage`, persist it between invocations, and pass `resume` on the next run
- **Schema-Validated Continuity:** the follow-up's `output_format` schema requires the reply to echo the previous review's id and finding ids, so the resume link is a field you can assert on
- **Typed Failure Path and Greppable Output:** the `VERDICT:` line prints from the structured reply's own field, the completion line prints only after verified success, and a narrow `ResultError` catch makes a bound-exceeded run exit non-zero with `REVIEW-RUN-INCOMPLETE`
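
The options and the continuity check can be sketched together. The option names come from the list above; the limits, the state-file layout, the reply field names, and the helper names are hypothetical and may differ from the companion script.

```python
import json
from pathlib import Path

READ_ONLY = ["Read", "Glob", "Grep"]


def review_options(state_path: Path) -> dict:
    """Keyword arguments for ClaudeAgentOptions; resumes when state exists."""
    options = {
        "tools": READ_ONLY,  # which built-in tools exist
        "allowed_tools": READ_ONLY,  # which run without prompting
        "permission_mode": "dontAsk",
        "max_turns": 30,  # hypothetical cap
        "max_budget_usd": 2.0,  # hypothetical cap
    }
    if state_path.exists():
        options["resume"] = json.loads(state_path.read_text())["session_id"]
    return options


def save_state(state_path: Path, session_id: str, review_id: str, finding_ids: list) -> None:
    """Persist what the next run needs (hypothetical layout)."""
    state = {"session_id": session_id, "review_id": review_id, "finding_ids": finding_ids}
    state_path.write_text(json.dumps(state))


def continuity_holds(state_path: Path, reply: dict) -> bool:
    """True if the follow-up echoed the stored ids (hypothetical field names)."""
    state = json.loads(state_path.read_text())
    same_review = reply.get("previous_review_id") == state["review_id"]
    same_findings = set(reply.get("previous_finding_ids", [])) == set(state["finding_ids"])
    return same_review and same_findings
```

Run `continuity_holds` before `save_state`, since saving overwrites the ids the reply is checked against.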

### [Unblocking code review with the Claude Agent SDK](pr_review_crew/pr_review_crew.ipynb)

Put a team of agents on a pull request. One agent finds bugs, a fresh one proves each with a failing test, and a patcher fixes each proven bug. Code, not an agent, decides every proof and every fix. The notebook follows one pull request through the three steps.

[Unblocking Code Review with Claude Managed Agents](../managed_agents/CMA_review_pull_requests.ipynb) builds the same steps on Managed Agents. The full app, with triage, a skeptic, review, repair and a GitHub Actions workflow, is [pr-review-crew](https://github.com/anthropics/claude-quickstarts/tree/main/pr-review-crew) in claude-quickstarts. [Build a Scheduled Repository Reviewer](scheduled_repository_reviewer/scheduled_repository_reviewer.ipynb) is this recipe's counterpart: there, one read-only agent reviews a whole repository on a schedule, whereas this team reviews each pull request and writes fixes.

**Key Concepts:**
- **One bug-hunting agent with two copies of the code:** it runs the same input on the pull request's code and on the code from before it
- **Proof decided by code:** a fresh session writes the failing tests, our code runs each twice on both versions, and a rule in code makes the call
- **Hooks, auto mode and a jail:** a `PreToolUse` hook refuses reads outside the session's folders and edits to tests, auto mode reviews the riskier calls, and a shell prefix runs every command in a bubblewrap jail with no network and no API key, the same jail our own test runs use
- **Fixes checked by code:** a fix stands only if its proving test passes, no other test breaks, no protected file changed and the patch changes something
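
The fix decision reduces to a small predicate. In this sketch, `fix_stands` mirrors the four conditions above; all names are hypothetical.

```python
def fix_stands(
    proving_test_passes: bool,
    newly_failing_tests: set[str],
    changed_files: set[str],
    protected_files: set[str],
) -> bool:
    """Accept a fix only when all four conditions hold."""
    return (
        proving_test_passes
        and not newly_failing_tests  # no other test breaks
        and changed_files.isdisjoint(protected_files)  # no protected file changed
        and bool(changed_files)  # the patch changes something
    )
```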

## Background

### The Evolution of the Claude Agent SDK

Claude Code has become one of Anthropic's most successful products, and not only for its state-of-the-art coding capabilities. The more fundamental reason is that **Claude is exceptionally good at agentic work**.

What makes Claude Code special isn't just code understanding; it's the ability to:
- Break down complex tasks into manageable steps autonomously
- Use tools effectively and make intelligent decisions about which tools to use and when
- Maintain context and memory across long-running tasks
- Recover gracefully from errors and adapt approaches when needed
- Know when to ask for clarification versus when to proceed with reasonable assumptions

These capabilities make Claude Code the closest thing to a "bare metal" harness for Claude's agentic power: a minimal yet complete interface that exposes the model's capabilities with the least possible overhead.

### Beyond Coding: The Agent Builder's Toolkit

Originally an internal tool built by Anthropic engineers to accelerate development workflows, the SDK revealed unexpected potential once it was public. After the release of the Claude Agent SDK and its GitHub integration, developers began using it for tasks far beyond coding:

- **Research agents** that gather and synthesize information across multiple sources
- **Data analysis agents** that explore datasets and generate insights
- **Workflow automation agents** that handle repetitive business processes
- **Monitoring and observability agents** that watch systems and respond to issues
- **Content generation agents** that create and refine various types of content

The pattern was clear: the SDK had inadvertently become an effective agent-building framework. Its architecture, designed to handle software development complexity, proved remarkably well-suited for general-purpose agent creation.

This recipe series shows how to use the Claude Agent SDK to build efficient agents across domains, from simple automation to complex enterprise systems.

## Contributing

Found an issue or have a suggestion? Please open an issue or submit a pull request!
